# Investigation checklists

Reference for the `incident-investigate` skill. Run through the relevant list whenever a number
surprises you, before you post it as a finding.

## Is it real?

Before treating an alert as an outage, rule out the ways a healthy system produces a scary graph.

- **Data gap vs real drop.** A throughput or success metric that falls to zero may mean the
  service stopped, or that the agent/exporter stopped reporting. Check a second, independently
  collected signal for the same service (load balancer request count, a downstream consumer's
  intake, host-level CPU). If the second signal is flat-normal, suspect the pipeline, not the
  service.
- **Evaluation window vs actual duration.** A monitor with a 15-minute window can still be red ten
  minutes after a two-minute blip ended. Read the raw series at native resolution and state how
  long the condition actually held.
- **Count vs rate.** A count of 500 errors over an hour at 50k rpm (3M requests) is about 0.017%.
  Always convert to a rate against the matching denominator, and say which denominator.
- **Sampling.** Traces and some log indexes are sampled; error paths are often sampled at a higher
  rate than success paths. Don't compute ratios across differently sampled sources.
- **Clock and timezone.** Confirm the dashboard, the alert, the deploy tool, and the chat are all
  being read in the same timezone. A one-hour offset manufactures false "just before" correlations.
- **Default aggregation hiding per-shard problems.** Dashboards default to avg or sum across
  hosts/pods. Switch to max, or group by host/pod/shard, before saying "the service" is fine or
  broken. The reverse trap: a consumer pinned to one series of a per-instance metric may be reading
  a dead instance's last minutes. Aggregate across series in the query; never index into the list.
- **Synthetic vs real traffic.** A synthetic check failing from one probe location is a probe
  problem until a second location or real-user signal agrees.
- **Already over.** Check whether the signal has recovered before you start; say so immediately if
  it has, then decide whether it still needs explaining.
- **New metric vs new behaviour.** A ratio that steps from nothing to the alert level exactly at a
  deploy and then holds flat may be new instrumentation counting failures the old build produced
  silently. Check whether the metric had data before the rollout before calling it a regression.
- **Stale feed vs healthy signal.** The full rule is "Confirm evidence is current before citing
  it" under the SKILL's "Digging deeper": read the newest point's timestamp first, and treat a
  stalled feed as a finding, never as "looks fine".
- **Blame vs still happening.** The full rule is "A blame verdict names what started it, not what
  is happening now" under the SKILL's "Digging deeper": confirm the symptom is still present
  before naming a blamed change as the live cause.
- **Anomaly monitors have their own failure modes.** "Below the band" is not "near zero": compare
  with the same hour on the same weekday in previous weeks. A burst inside the lookback inflates the
  band so normal traffic reads low; a long dip drags it down, so "recovered" may only mean the detector
  adapted.
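
The count-vs-rate and sampling checks come down to arithmetic. A minimal sketch, reusing the 500
errors at 50k rpm figure; the sampling rates (all error traces kept, 1% of success traces kept) and
the helper name are assumptions for illustration, not any tracing backend's defaults.

```python
def rate_pct(part: float, total: float) -> float:
    """Hypothetical helper: express part as a percentage of total."""
    return 100.0 * part / total


errors = 500
requests = 50_000 * 60  # 50k rpm for one hour: the matching denominator
true_rate = rate_pct(errors, requests)

# Assumed sampling: every error trace is kept, 1 in 100 success traces is kept.
sampled_errors = errors
sampled_successes = (requests - errors) // 100
sampled_rate = rate_pct(sampled_errors, sampled_errors + sampled_successes)

print(f"unsampled: {true_rate:.3f}%")  # unsampled: 0.017%
print(f"from traces: {sampled_rate:.2f}%")  # from traces: 1.64%
```

Under these assumed rates the trace-derived ratio is roughly 100 times too high, even though both
numbers describe the same hour.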
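
The stale-feed, actual-duration, and already-over checks can be run in one pass over the raw
series. A minimal sketch, assuming evenly spaced `(timestamp, value)` points sorted oldest first;
`summarize`, the threshold, the freshness bound, and the sample values are all hypothetical.

```python
from datetime import datetime, timedelta, timezone


def summarize(points, threshold, step, now, max_age):
    """Hypothetical helper: return (state, total time spent over threshold)."""
    # Freshness first: a stalled feed is a finding, never "looks fine".
    if not points or now - points[-1][0] > max_age:
        return "stale", None
    # Each breaching sample is assumed to stand for one full step.
    held = step * sum(1 for _, value in points if value > threshold)
    if not held:
        return "never breached", held
    state = "ongoing" if points[-1][1] > threshold else "recovered"
    return state, held


# Made-up 1-minute series with a two-minute blip at 14:02 and 14:03.
step = timedelta(minutes=1)
start = datetime(2024, 1, 29, 14, 0, tzinfo=timezone.utc)
points = [(start + i * step, 9.0 if i in (2, 3) else 0.1) for i in range(15)]
now = start + 15 * step

state, held = summarize(points, 5.0, step, now, max_age=3 * step)
print(state, held)  # recovered 0:02:00
```

A monitor that takes the max over a 15-minute window would still be red at 14:15 on this series;
the raw points show a two-minute condition that has already ended.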
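
A small sketch of the one-hour-offset trap, assuming a deploy tool that displays UTC+1 and a
dashboard that displays UTC; both timestamps are invented for illustration.

```python
from datetime import datetime, timedelta, timezone

# Assumed sources: deploy tool shows UTC+1, dashboard shows UTC.
deploy = datetime(2024, 1, 29, 14, 0, tzinfo=timezone(timedelta(hours=1)))
onset = datetime(2024, 1, 29, 14, 5, tzinfo=timezone.utc)

# Reading both clocks at face value discards the offsets.
apparent_gap = onset.replace(tzinfo=None) - deploy.replace(tzinfo=None)
# Subtracting aware datetimes accounts for the offsets.
actual_gap = onset - deploy

print(apparent_gap)  # 0:05:00
print(actual_gap)  # 1:05:00
```

What looked like "deployed five minutes before onset" was more than an hour earlier.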
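
Both aggregation traps show up in one small example. A sketch assuming each series arrives as
`(pod, seconds since last point, CPU %)`; the pod names, values, and 120 s freshness cutoff are
hypothetical.

```python
from statistics import fmean

# Made-up per-pod series: one dead pod listed first, one saturated live pod.
series = [("pod-old", 3600, 5.0)]
series += [(f"pod-{i}", 15, 30.0) for i in range(9)]
series += [("pod-9", 15, 100.0)]

MAX_AGE_S = 120  # assumed freshness cutoff
live = [(pod, cpu) for pod, age, cpu in series if age <= MAX_AGE_S]

pinned = series[0][0]  # indexing into the list picks the dead pod
average = fmean(cpu for _, cpu in live)  # the average hides the saturated pod
worst_pod, worst_cpu = max(live, key=lambda item: item[1])

print(pinned)  # pod-old
print(average)  # 37.0
print(worst_pod, worst_cpu)  # pod-9 100.0
```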

## Common measurement traps

- **Averages hide tails.** When 2% of requests take 30 s, mean latency rises by only about 0.6 s,
  a fiftieth of what those users wait. Look at p99 and max, and at the count of requests over an
  absolute bound (e.g. >5 s).
- **Pick the control that matches the question.** For "is this level unusual?" compare with the
  same hour on the same weekday in previous weeks: traffic has a daily and weekly shape, so 09:00
  Monday vs 08:00 Monday proves nothing. For "when did it start?" the minutes just before onset are
  the right control, because that is where the step shows.
- **Percent of what?** A ratio whose denominator also moved (fewer requests during an outage,
  because clients gave up) can fall while absolute failures rise. Quote the numerator, the
  denominator, and the ratio together.
- **Success-rate monitors that don't see the failure.** Many "availability" ratios count only the
  service's own 5xx. Timeouts surfaced as 499/504 at a proxy in front of it, 4xx from auth or quota
  failures, and requests that never arrived are invisible to them. Ask what the numerator and
  denominator literally count.
- **Where in the stack you count changes the number.** A client that retries turns one failed
  user action into several failed calls further in, so inner-layer error counts overstate impact
  (use the outermost layer for that) while accurately describing load on the dependency. The
  reverse distortion appears once a limiter, shedder, or breaker trips: the traffic you observe
  behind it is only what was admitted, so read the rejected/dropped counter or client-side
  attempts to learn what was actually asked for.
- **Deploy markers lie a little.** "Deployed at 14:08" may be when rollout *started*; the last pod
  may have flipped at 14:20. Use per-version traffic share over time, not the marker, to place
  onset against a deploy.
- **Units.** ms vs s, bytes vs bits, per-second vs per-minute, percent vs ratio. State the unit next
  to every number you post.
- **A retry that worked is evidence, not a fix.** When re-running the failed thing made it pass
  and nothing else changed, the cause (a race, a dependency blip) is still there and will be
  back. Report it as unresolved with the retry noted; never close on it.
- **The test that "verified" it may bypass the broken part.** An end-to-end check proves only the
  path it actually enters: one that injects its input downstream of the failing component has
  never exercised that component, however green it runs. Before trusting "verified", ask where
  the check enters the pipeline, and verify a fix through the same door the real traffic uses.
- **Identity through a proxy is the last hop's.** On a permission error that "can't be happening"
  because the caller is plainly granted access, remember that the receiver sees the identity of the
  last hop (a proxy, a forwarding service account), not the originator's. Read the receiver's own
  log for the principal that actually arrived before touching any grant.
- **Automation undoes manual fixes.** A hand-applied config change that vanished within hours
  usually means deployment automation re-applied its template over it. The durable fix lands in
  the template; the manual change only buys time until the next apply.
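
To see how an average hides a tail, here is a minimal sketch with 2% of requests at 30 s. The
100 ms latency for the other 98% is an assumption, and the hypothetical `percentile` helper uses
the nearest-rank method, which may differ slightly from what a given dashboard computes.

```python
import math
from statistics import fmean


def percentile(values, pct: int) -> float:
    """Hypothetical helper: nearest-rank percentile, for pct in 1..100."""
    ordered = sorted(values)
    return ordered[math.ceil(pct * len(ordered) / 100) - 1]


# Seconds. Assumed: 980 requests at 0.1 s, 20 requests (2%) at 30 s.
latencies = [0.1] * 980 + [30.0] * 20

mean_s = fmean(latencies)
p99_s = percentile(latencies, 99)
over_bound = sum(1 for s in latencies if s > 5.0)  # count over an absolute bound

print(f"mean {mean_s:.2f} s, p99 {p99_s:.0f} s, {over_bound} over 5 s")
# mean 0.70 s, p99 30 s, 20 over 5 s
```

A tail smaller than 1% of requests would slip under p99 as well, which is why max and the count
over a bound belong next to it.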
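
The same-hour, same-weekday control can be sketched as follows, assuming hourly request rates keyed
by local wall-clock time. The helper name, the three-week lookback, the choice of median, and the
values are all hypothetical.

```python
from datetime import datetime, timedelta
from statistics import median


def same_weekday_baseline(hourly, at, weeks=3):
    """Hypothetical helper: median of the same hour over the previous weeks."""
    return median(hourly[at - timedelta(weeks=k)] for k in range(1, weeks + 1))


# Made-up rpm values; all four dates are Mondays.
hourly = {
    datetime(2024, 1, 8, 9): 49_000,
    datetime(2024, 1, 15, 9): 52_000,
    datetime(2024, 1, 22, 9): 50_000,
    datetime(2024, 1, 29, 8): 20_000,
    datetime(2024, 1, 29, 9): 51_000,
}
at = datetime(2024, 1, 29, 9)

vs_previous_hour = hourly[at] / hourly[at - timedelta(hours=1)]
vs_baseline = hourly[at] / same_weekday_baseline(hourly, at)

print(f"{vs_previous_hour:.2f}x the previous hour")  # 2.55x the previous hour
print(f"{vs_baseline:.2f}x a usual Monday 09:00")  # 1.02x a usual Monday 09:00
```

The median is used so that one unusual week in the lookback does not drag the baseline with it.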
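
One way to avoid the "percent of what?" trap is to never format a ratio on its own. A sketch with a
hypothetical `quote` helper and invented counts, showing the ratio and the failure count moving in
opposite directions as the denominator shifts.

```python
def quote(failures: int, requests: int) -> str:
    """Hypothetical helper: numerator, denominator, and ratio in one string."""
    return f"{failures:,} / {requests:,} requests = {failures / requests:.1%}"


# Made-up counts for three windows of equal length.
before = quote(1_000, 10_000)
more_traffic = quote(1_500, 30_000)  # failures up, ratio down
clients_gave_up = quote(600, 2_000)  # failures down, ratio up

print(before)  # 1,000 / 10,000 requests = 10.0%
print(more_traffic)  # 1,500 / 30,000 requests = 5.0%
print(clients_gave_up)  # 600 / 2,000 requests = 30.0%
```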
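
The layer you count at distorts the number in both directions. A rough sketch, assuming two
retrying layers with three attempts each, a dependency that fails every call, and made-up limiter
counters.

```python
import math

# Retries multiply inward. Assumed: client and gateway each make 3 attempts,
# and every attempt fails, so this is the worst case.
failed_user_actions = 100
attempts_per_layer = [3, 3]
failed_inner_calls = failed_user_actions * math.prod(attempts_per_layer)

# A tripped limiter hides demand: only admitted requests are visible behind it.
admitted, rejected = 4_000, 6_000  # made-up counters
demand = admitted + rejected

print(failed_inner_calls)  # 900
print(f"{admitted / demand:.0%} of demand visible behind the limiter")
# 40% of demand visible behind the limiter
```

Here 100 is the user impact and 900 is the load on the dependency; both are true, and they answer
different questions.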
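
Placing onset against a deploy means treating the rollout as a window rather than an instant. A
minimal sketch, assuming per-version request counts sorted by time; `rollout_window` and the counts
are hypothetical, with the 14:08 and 14:20 endpoints borrowed from the checklist.

```python
def rollout_window(samples):
    """Hypothetical helper: (first new-version traffic, first all-new sample)."""
    started = next((t for t, _, new in samples if new > 0), None)
    finished = next((t for t, old, new in samples if old == 0 and new > 0), None)
    return started, finished


# Made-up rows: (time, requests on old version, requests on new version).
samples = [
    ("14:06", 1000, 0),
    ("14:08", 900, 100),
    ("14:14", 500, 500),
    ("14:20", 0, 1000),
]
new_share = {t: new / (old + new) for t, old, new in samples}

print(rollout_window(samples))  # ('14:08', '14:20')
print(new_share["14:14"])  # 0.5
```

If the new build is the cause, the symptom would usually climb with `new_share`; a step to full
severity while the share is still small suggests looking elsewhere too.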

## Thinking about severity

Every org names and cuts its severity levels differently. The team's own levels, what each one
means here, who declares an incident, and how often status updates go out are captured by
`oncall-init` in that team's section of the oncall memory. Use those, in their words; they take
precedence over anything below. This section covers only how to reason towards a guess when the
oncall memory is silent or you need to argue for a level.

Ask, roughly in this order:

- **How broad is the user impact?** Everyone, a region or cohort, one customer, internal only,
  nobody yet. Say it as what people experience ("can't check out"), then the share.
- **Is it growing?** A flat 2% is a different problem from 2% and doubling every ten minutes.
  Trend beats level; look at the last few points, not just the current one.
- **Is data, money, or safety at risk?** Data being lost, corrupted or exposed, payments taken or
  missed wrongly, or anything with a safety or legal edge ranks high even when few users notice.
- **Is there a workaround, and is margin left?** Urgency drops when users can retry or take another
  path, or when a temporary mitigation is holding; running on the last replica, zone or provider
  raises it even while nothing is failing yet.
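
For "is it growing?", a doubling time is one way to put the trend into words. A rough sketch,
assuming roughly exponential growth between the first and last of a few recent points;
`doubling_minutes` and the sample values are hypothetical.

```python
import math


def doubling_minutes(points):
    """Hypothetical helper: points are (minute, error %), oldest first.

    Returns None when the level is flat, falling, or starts at zero.
    """
    (t0, first), (t1, last) = points[0], points[-1]
    if first <= 0 or last <= first:
        return None
    # Elapsed time divided by the number of doublings observed.
    return (t1 - t0) / math.log2(last / first)


# Made-up series: both end at 2%, only one is growing.
flat = [(0, 2.0), (10, 2.0), (20, 2.0)]
growing = [(0, 0.5), (10, 1.0), (20, 2.0)]

print(doubling_minutes(flat))  # None
print(doubling_minutes(growing))  # 10.0
```

Using only the endpoints makes this sensitive to noise, so read it alongside the graph rather than
in place of it.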

State severity as a guess in the org's own terms, plus the one fact that would move it up or down.
Don't attach a confidence scale or a percentage to it: certainty is expressed with the words in the
skill's finding format (confirmed / probable / possible / unlikely / ruled out), and only about the
cause. Recommending a level or a change is your job; declaring it belongs to a human, namely
whoever the oncall memory says does that here.
