# Handoff report template

Skeleton for the `oncall-handoff` skill. Copy the headings, follow the one-line guidance
under each, then delete the guidance and any section that would be empty. The team's own process
may override this template: where the team's playbook, runbook, imported custom-instructions
doc, oncall memory, or a person in the channel defines a different one, use theirs.

Five sections at most, fewer when the window was quiet. If the report does not fit on two phone
screens, something in it is not pulling its weight.

---

**Oncall handoff: `<rotation>` — `<start>` to `<end>` `<tz>`** *(partial, as of HH:MM TZ —
only if the window isn't over)*
Outgoing: `<name>`
Incoming: `<name>`

**Start here:** the single most important item for the incoming oncall — one line with its next
step and the thread link. One item, never a list; everything else waits for the sections below.

## TL;DR
Two short sentences a reader with no context can follow: whether anything is degraded right now,
what is most likely to page them next, and which one open item they must not drop. No jokes here.

## Open items
One line per item, most urgent first. Carried-forward items are marked *(carried, still open)* or
*(carried, dormant — unchanged since `<date>`)*; with no previous report, the SKILL's Inputs rule
applies: omit the markers and add no meta lines. A workaround holding the system together is an open
item: say what removes it and when. The link is the Slack thread where the item was handled, plus
the incident channel when one exists.
- `<item>` — `<next step, imperative>` — `<who, plain-text name/team>` — `<thread link>`
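
The marker choice can be sketched in a few lines of Python (guidance only, not part of the report).
The function name and parameters are hypothetical, and the caller says whether an item is dormant.

```python
from datetime import date
from typing import Optional, Set

DASH = "\u2014"  # the dash used inside the dormant marker


def carried_marker(
    item_id: str,
    last_changed: date,
    previous_ids: Optional[Set[str]],
    dormant: bool,
) -> str:
    """Return the carry-forward marker for one open item (hypothetical helper)."""
    # No previous report (None), or an item that is new this window: no marker.
    if previous_ids is None or item_id not in previous_ids:
        return ""
    if dormant:
        since = last_changed.isoformat()
        return f"*(carried, dormant {DASH} unchanged since {since})*"
    return "*(carried, still open)*"
```

Passing `None` when there is no previous report, rather than an empty set, keeps that case explicit
at the call site even though both produce no marker.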

## Incidents
An event qualifies only through a high-urgency page or a formal declaration. One block each, newest
first. Four bullets; if a fifth is needed, the incident deserves a postmortem, not a longer block.

**`<date>` `<short title>`** (`<SEV>`, `<start>`–`<mitigated>` `<tz>`) — `<thread link>` ·
`<incident channel link, if one exists>`
- What happened: one plain-words sentence saying what the service does and what went wrong, before
  any metric or monitor name.
- Impact: `<number>` `<unit>` over `<window>` (`<% of what>`); who noticed first.
- Cause and fix: `<confirmed cause + evidence link>`, fixed by `<what changed>` `<link>` — say if the
  fix is temporary. Or "undiagnosed, contained by `<action>`".
- Watch for: the metric or query that would show it returning, with the link.
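
A minimal sketch of the Impact bullet's arithmetic (guidance only, not part of the report). The
helper name, its parameters, and the one-decimal rounding are assumptions, and the numbers in the
usage line are made up.

```python
def impact_line(
    affected: int, total: int, unit: str, window: str, population: str, noticed_by: str
) -> str:
    """Format the Impact bullet (hypothetical helper).

    Assumption: `affected` and `total` are counted over the same window.
    """
    # Reject inputs that would give a meaningless percentage.
    if total <= 0 or not 0 <= affected <= total:
        raise ValueError("need 0 <= affected <= total and total > 0")
    share = 100 * affected / total
    return (
        f"- Impact: {affected:,} {unit} over {window} "
        f"({share:.1f}% of {population}); first noticed by {noticed_by}."
    )


# Made-up figures for illustration.
print(impact_line(300, 12_000, "failed requests", "30 min", "all requests", "support"))
```

Naming the population next to the percentage is what lets a reader with no context tell "2.5% of
all requests" from "2.5% of customers".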

If the explanation involves more than two systems, post a simple mechanism flow diagram (boxes and
arrows: what broke, what it hit, what the user saw, what recovered it) as its own message with a
one-line caption.

## Alerts and pages
`<N>` pages (`<H>` high-urgency), `<M>` distinct monitors, vs `<N'>` / `<M'>` in the previous window.
`<B>` in business hours, `<F>` off-hours (nights and weekends, measured against the team's workday
in channel-local time). Intake: `<R>` of `<N>` got any human response (an ack, a reply, an action);
the rest fired into silence.
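
One way to derive those six counts, as a sketch (guidance only, not part of the report). The `Page`
record and its fields are hypothetical, and the Monday to Friday, 09:00 to 17:00 workday is an
assumed default; substitute the team's real hours and the channel's timezone.

```python
from dataclasses import dataclass
from datetime import datetime, time, tzinfo
from typing import Dict, Sequence


@dataclass(frozen=True)
class Page:  # hypothetical record, not a real paging API type
    monitor: str
    fired_at: datetime  # must be timezone-aware
    high_urgency: bool
    responded: bool  # any ack, reply, or action


def in_business_hours(moment: datetime, channel_tz: tzinfo) -> bool:
    # Convert first: the weekday and hour depend on the channel's timezone.
    local = moment.astimezone(channel_tz)
    # Assumption: Monday to Friday, 09:00 inclusive to 17:00 exclusive.
    return local.weekday() < 5 and time(9) <= local.time() < time(17)


def page_counts(pages: Sequence[Page], channel_tz: tzinfo) -> Dict[str, int]:
    """Return the values for the N, H, M, B, F, and R placeholders."""
    business = sum(in_business_hours(p.fired_at, channel_tz) for p in pages)
    return {
        "N": len(pages),
        "H": sum(p.high_urgency for p in pages),
        "M": len({p.monitor for p in pages}),
        "B": business,
        "F": len(pages) - business,  # off-hours is everything else
        "R": sum(p.responded for p in pages),
    }
```

Running the same function over the previous window's pages gives `<N'>` and `<M'>`, so both windows
are counted by the same rule.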

| Alert | Count | Actionable? | Verdict |
|---|---|---|---|
| `<monitor name>` | `<n>` | yes / no / once | `<what it meant, or a tuning proposal>` `<thread link>` |

Every row links the Slack thread where that alert was handled (in the verdict column or as a
separate link), plus the incident channel when one exists.

List the monitors that account for most of the fires (usually a handful), then one aggregate line for
the remainder: "`<k>` other monitors, `<n>` fires". "Actionable" means a human did something other
than acknowledge.

A monitor that fired repeatedly with nothing actionable gets its proposal (tune to what value,
re-route, convert to a ticket, or delete) in the verdict column rather than a section of its own.
Name each proposal's kind: **coverage** (a human noticed something no rule watched), **late** (the
rule fired long after onset), or **noise** (fired repeatedly, ignored). This is the same taxonomy
the postmortem skill uses for detection gaps.

Two further hygiene rows take one line each, when they apply: a pending promotion, and a playbook
entry whose misses now rival its hits. The rules for both live in the SKILL's step 4.
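
The row selection can be sketched as follows (guidance only, not part of the report). The `Alert`
record is hypothetical, and the caller passes the share that counts as "most of the fires". Alerts
tied to an incident are skipped, since each item has one home. The sketch does not fill in the
verdict column.

```python
from collections import Counter
from dataclasses import dataclass
from typing import List, Optional, Sequence, Tuple


@dataclass(frozen=True)
class Alert:  # hypothetical record
    monitor: str
    acted: bool  # a human did something beyond acknowledging
    incident_id: Optional[str] = None


def alert_rows(
    alerts: Sequence[Alert], share: float
) -> Tuple[List[Tuple[str, int, int]], Optional[str]]:
    """Return (monitor, count, actionable count) rows and the remainder line, if any."""
    # Alerts that belong to an incident are counted in the incident block.
    standalone = [a for a in alerts if a.incident_id is None]
    ranked = Counter(a.monitor for a in standalone).most_common()
    acted = Counter(a.monitor for a in standalone if a.acted)

    rows: List[Tuple[str, int, int]] = []
    listed = 0
    # Take the noisiest monitors until the listed fires reach the target share.
    for monitor, count in ranked:
        if listed >= share * len(standalone):
            break
        rows.append((monitor, count, acted[monitor]))
        listed += count

    rest = ranked[len(rows):]
    if not rest:
        return rows, None  # nothing left over, so no aggregate line
    return rows, f"{len(rest)} other monitors, {sum(n for _, n in rest)} fires"
```

A row with no actionable fires and a high count is the usual candidate for a **noise** proposal.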

## Notes for next oncall
Dated, concrete, short. Planned maintenance, a flaky dependency to distrust, a customer
mid-migration, a runbook step that turned out wrong (with the correction). Add one line for requests
the outgoing oncall fielded, if there were enough to form a pattern: "access requests ×4, all for
the same dashboard `<link>`".

---

## Compact variant — weekly digest

For a broad audience; fits in one screen. Group by service, not by category.

**Oncall week `<start>`–`<end>` `<tz>`** — `<N>` pages (`<H>` high), `<I>` incidents, `<O>` items open.
- **checkout-api** — 1 incident (SEV2, 42 min, ~2.7k failed checkouts, fixed by rollback
  `<link>`). 6 pages, 2 actionable. Open: retry budget change `<link>`.
- **payments-worker** — 0 incidents. 9 pages, 0 actionable, so proposing a threshold change `<link>`.
- **search-svc** — quiet.

Carried forward: `<n>` items, `<r>` resolved this week. Full report: `<link>`.
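
A minimal sketch of grouping the digest's counts by service (guidance only, not part of the digest).
The function and its input shapes are hypothetical, and the caller names the quiet services.
Incident details, open items, and links are not produced by this sketch.

```python
from collections import Counter
from typing import Dict, Sequence, Tuple


def plural(n: int, noun: str) -> str:
    return f"{n} {noun}" if n == 1 else f"{n} {noun}s"


def service_summaries(
    services: Sequence[str],
    pages: Sequence[Tuple[str, bool]],  # (service, actionable), an assumed shape
    incidents: Sequence[str],  # one service name per incident, an assumed shape
    quiet: Sequence[str],  # services to report as "quiet."
) -> Dict[str, str]:
    """Return the count portion of each service's digest line (hypothetical helper)."""
    fired = Counter(service for service, _ in pages)
    actionable = Counter(service for service, acted in pages if acted)
    declared = Counter(incidents)

    summaries = {}
    for service in services:
        if service in quiet:
            summaries[service] = "quiet."
            continue
        summaries[service] = (
            f"{plural(declared[service], 'incident')}. "
            f"{plural(fired[service], 'page')}, {actionable[service]} actionable."
        )
    return summaries
```

Iterating over the service list, not over the pages, is what keeps a quiet service in the digest.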

---

## Writing rules

Every section follows the SKILL's "How to write it — simple, for a reader with no context"
section: plain short sentences, users before metrics, glossed metrics, expanded acronyms, and
diagrams and charts as their own captioned messages. The rules below add format checks on top:

- Quantify: replace qualitative words with the figure and its window, linked to where it came from.
- Link everything a reader might want to open: incidents, threads, monitors, changes, tickets.
  Every incident block, open item, and alerts-table row links the Slack thread where it was
  handled, plus the incident channel when one exists.
- Link to restricted incident channels rather than quoting them; no customer or individual names
  in the weekly digest.
- One home per item. If an alert belongs to an incident, it's counted there, not again in the table.
- Drop empty sections; never write "None" or "N/A".
- Absolute times with timezone. Names as plain text, no @-mentions.
- The system and the customer are the subjects of sentences; the oncall engineer is not.
- One dry aside is allowed where the numbers have already earned it — the full rule lives in the
  SKILL's step 4.
